# Text-to-SQL with Claude

Learn how to generate complex SQL queries from natural language using prompting techniques, self-improvement, and retrieval-augmented generation (RAG).
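
As a rough illustration of how these three pieces can fit together, here is a minimal sketch, not the notebook's implementation. It assumes that self-improvement means retrying with the database error fed back into the prompt, and it swaps in keyword overlap for embedding-based retrieval. The helpers `retrieve_schema`, `text_to_sql`, and `fake_model`, the prompt wording, and the sample tables are all hypothetical; `fake_model` stands in for a call to Claude.

```python
import re
import sqlite3
from typing import Callable


def retrieve_schema(conn: sqlite3.Connection, question: str, k: int = 1) -> str:
    """Hypothetical retrieval step: return the k table definitions most similar to the question."""
    # Assumption: keyword overlap stands in for embedding similarity.
    words = set(re.findall(r"[a-z]+", question.lower()))
    tables = [row[0] for row in conn.execute("SELECT sql FROM sqlite_master WHERE type = 'table'")]
    tables.sort(key=lambda ddl: len(words & set(re.findall(r"[a-z]+", ddl.lower()))), reverse=True)
    return "\n".join(tables[:k])


def text_to_sql(
    conn: sqlite3.Connection,
    question: str,
    ask_model: Callable[[str], str],
    max_attempts: int = 3,
) -> tuple[str, list]:
    """Hypothetical loop: prompt, execute, and retry with the error message on failure."""
    prompt = f"Schema:\n{retrieve_schema(conn, question)}\n\nQuestion: {question}\nReturn only SQL."
    for _ in range(max_attempts):
        sql = ask_model(prompt)
        try:
            return sql, conn.execute(sql).fetchall()
        except sqlite3.Error as err:
            # Assumption: self-improvement means showing the model its failed query and the error.
            prompt += f"\n\nPrevious query:\n{sql}\nError: {err}\nReturn a corrected query."
    raise RuntimeError(f"No valid query after {max_attempts} attempts")


def fake_model(prompt: str) -> str:
    """Hypothetical stand-in for Claude: uses a wrong column until it sees an error."""
    column = "salary" if "Error:" in prompt else "pay"
    return f"SELECT name FROM employees WHERE {column} > 100"


# Hypothetical sample database.
conn = sqlite3.connect(":memory:")
conn.execute("CREATE TABLE employees (name TEXT, salary INTEGER)")
conn.execute("CREATE TABLE products (title TEXT, price INTEGER)")
conn.executemany("INSERT INTO employees VALUES (?, ?)", [("Ada", 120), ("Bob", 90)])

sql, rows = text_to_sql(conn, "Which employees have a salary above 100?", fake_model)
print(rows)  # [('Ada',)]
```

This loop only catches queries that fail to execute; a query that runs but answers the wrong question still needs evaluation against expected results.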

## Contents

- `guide.ipynb`: Main tutorial notebook
- `data/`: Data files for examples and testing
- `evaluation/`: Evaluation scripts using Promptfoo

For evaluation instructions, see `evaluation/README.md`.
