
# Evaluations with Promptfoo

### A Note on This Evaluation Suite

1) Be sure to follow the instructions below, especially the prerequisites about required packages.

2) Running the full eval suite may require higher-than-normal rate limits. Consider running only a subset of the tests in promptfoo.

3) Not every test will pass out of the box - we've designed the evaluation to be moderately challenging.
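
If rate limits are a concern, one option is to cap both the number of tests and the number of parallel requests. This is a minimal sketch: `run_subset` is a hypothetical helper name, and it assumes your promptfoo version supports the `--filter-first-n` and `--max-concurrency` flags (check `npx promptfoo@latest eval --help`).

```shell
# Hypothetical helper: run only the first N tests (default 3), one request at a time.
# Assumption: --filter-first-n and --max-concurrency exist in your promptfoo version.
run_subset() {
  npx promptfoo@latest eval -c promptfooconfig.yaml \
    --filter-first-n "${1:-3}" \
    --max-concurrency 1
}
```

Once your environment is set up, running `run_subset 5` from the `evaluation` directory should evaluate only the first five test cases.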

### Prerequisites
To use Promptfoo, you will need Node.js and npm installed on your system. For installation instructions, follow [this guide](https://docs.npmjs.com/downloading-and-installing-node-js-and-npm).

You can install promptfoo using `npm` or run it directly using `npx`. In this guide, we will use `npx`.

*Note: For this example you do not need to run `npx promptfoo@latest init`, because this directory already contains an initialized `promptfooconfig.yaml` file.*

For more details, see the [official docs](https://www.promptfoo.dev/docs/getting-started).
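
Before running anything, it can help to confirm that the required tools are on your `PATH`. Here is a small sketch; `check_tools` is a hypothetical helper name, and including `python` is an assumption based on the prompts living in `prompts.py`.

```shell
# Hypothetical helper: report whether each named tool resolves to an executable file.
# Returns non-zero if at least one tool is missing.
check_tools() {
  missing=0
  for tool in "$@"; do
    # The -x test skips shell aliases, which do not resolve to a file path.
    if found=$(command -v "$tool") && [ -x "$found" ]; then
      echo "found: $tool ($found)"
    else
      echo "missing: $tool" >&2
      missing=1
    fi
  done
  return "$missing"
}

# Assumption: python is needed as well, since prompts come from prompts.py.
check_tools node npm npx python || echo "Install the missing tools before continuing."
```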

### Getting Started

To get started, set your ANTHROPIC_API_KEY environment variable, or other required keys for the providers you selected. You can do `export ANTHROPIC_API_KEY=YOUR_API_KEY`.

Then, `cd` into the `evaluation` directory and write `npx promptfoo@latest eval -c promptfooconfig.yaml --output ../data/results.csv`

Afterwards, you can view the results by running `npx promptfoo@latest view`.
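
These steps can be combined into one function. This is a sketch that assumes you are already in the `evaluation` directory and that the eval command may exit with a non-zero status when tests fail; `run_eval` is a hypothetical helper name.

```shell
# Hypothetical helper: check the API key, run the eval, then open the results viewer.
# Assumption: the current directory is `evaluation`.
run_eval() {
  if [ -z "${ANTHROPIC_API_KEY:-}" ]; then
    echo "Set ANTHROPIC_API_KEY first." >&2
    return 1
  fi

  # Assumption: failing tests may cause a non-zero exit, so warn and keep going.
  npx promptfoo@latest eval -c promptfooconfig.yaml --output ../data/results.csv \
    || echo "The eval reported failures or errors." >&2

  npx promptfoo@latest view
}
```

Calling `run_eval` opens the viewer even when some tests fail, which is useful here because not every test is expected to pass out of the box.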

### How it Works

The `promptfooconfig.yaml` file is the heart of our evaluation setup. It defines four main sections:

Prompts:
- Prompts are imported from the `prompts.py` file.
- These prompts are designed to test various aspects of the language model's performance.

Providers:
- This section configures which Claude model(s) we evaluate.

Tests:
- Test cases are defined here.
- These tests specify the inputs and expected outputs for our evaluations.
- Promptfoo offers various built-in test types (see docs), or you can define your own.

Output:
- Specifies the format and location of evaluation results.
- Promptfoo supports several output formats, including CSV and JSON.
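
To see how these sections fit together, the sketch below prints a minimal config of the same shape. It is not the contents of this directory's `promptfooconfig.yaml`: the helper `example_config`, the prompt function `generate_prompt`, the variable `user_query`, the test case, `MODEL_NAME`, and the output file name are all hypothetical placeholders.

```shell
# Hypothetical helper: print an illustrative config with one entry per section.
example_config() {
  cat <<'EOF'
prompts:
  # Hypothetical function name inside prompts.py
  - file://prompts.py:generate_prompt

providers:
  # Placeholder: replace MODEL_NAME with the Claude model to evaluate
  - id: anthropic:messages:MODEL_NAME

tests:
  # Hypothetical test case: the reply should contain "select" (case-insensitive)
  - vars:
      user_query: How many employees are there?
    assert:
      - type: icontains
        value: select

# Hypothetical output file; the extension selects the format
outputPath: example-results.csv
EOF
}

example_config
```

A substring check like this only confirms that the reply resembles SQL; a custom assertion would be needed to verify that the query returns the right rows.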

### Overriding the Python binary

By default, promptfoo will run `python` in your shell. Make sure `python` points to the appropriate executable.

If a `python` binary is not present, you will see a "python: command not found" error.

To override the Python binary, set the `PROMPTFOO_PYTHON` environment variable. You may set it to a path (such as `/path/to/python3.11`) or just an executable in your `PATH` (such as `python3.11`).
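
As a minimal sketch, you could point the variable at the first interpreter found on your system. The helper name `pick_python` and the order of candidates are assumptions; adjust them to match the environment where your packages are installed.

```shell
# Hypothetical helper: print the full path of the first candidate that is an executable file.
pick_python() {
  for candidate in "$@"; do
    if found=$(command -v "$candidate") && [ -x "$found" ]; then
      echo "$found"
      return 0
    fi
  done
  return 1
}

# Assumption: prefer python3.11, then fall back to python3 and python.
if py=$(pick_python python3.11 python3 python); then
  export PROMPTFOO_PYTHON="$py"
  echo "PROMPTFOO_PYTHON=$PROMPTFOO_PYTHON"
else
  echo "No Python interpreter found on PATH." >&2
fi
```

Run this in the same shell session as the eval command so that promptfoo inherits the exported variable.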